# `core`

This directory holds public modules that implement SDK functionality not tied to any specific resource.
